---
title: Claude Mythos 5
url: https://platform.claude.com/docs/en/models/mythos-5/overview
description: "Claude Mythos 5 reference: the same model as Claude Fable 5, offered for defensive cybersecurity work to organizations verified through Anthropic's verification programs. Model IDs, specifications, pricing, and migration resources. Claude Mythos 5.2 is the current Mythos model."
---

**Verification required.** Released June 9, 2026.

Most capable model for cybersecurity and biology research

Model ID: `claude-mythos-5`

Context window: 1M tokens · Max output: 128K tokens · Input pricing: $10 / MTok · Output pricing: $50 / MTok

[Announcement](https://www.anthropic.com/news/claude-fable-5-mythos-5) · [Migration guide](https://platform.claude.com/docs/en/models/fable-5-2/migration-guide#migrating-from-claude-mythos-5-to-claude-mythos-5-2)

Claude Mythos 5 is available only to organizations verified through Anthropic’s verification programs, such as the [Cyber Verification Program](https://support.claude.com/articles/14604842). It has the same specifications and pricing as Claude Fable 5. To request access, apply to the program that covers your use case.

[See Claude Fable 5](https://platform.claude.com/docs/en/models/fable-5/overview) · [How refusals and fallback work](https://platform.claude.com/docs/en/build-with-claude/refusals-and-fallback)

## How it compares

| Model | Context | Max output | Price / MTok | Thinking | Default effort | Knowledge cutoff |
| :---- | :---- | :---- | :---- | :---- | :---- | :---- |
| [Claude Fable 5.2](https://platform.claude.com/docs/en/models/fable-5-2/overview) | 1M | 128K | $8 / $40 | Adaptive (always on) | `high` | Jun 2026 |
| **Claude Mythos 5** (this model) | 1M | 128K | $10 / $50 | Adaptive (always on) | `high` | Jan 2026 |
| [Claude Opus 5.6](https://platform.claude.com/docs/en/models/opus-5-6/overview) | 1M | 128K | $4 / $20 | Adaptive (always on) | `medium` | Oct 2026 |
| [Claude Sonnet 5.6](https://platform.claude.com/docs/en/models/sonnet-5-6/overview) | 1M | 128K | $2 / $10 | Adaptive (always on) | `medium` | Oct 2026 |
| [Claude Haiku 5.5](https://platform.claude.com/docs/en/models/haiku-5-5/overview) | 1M | 128K | From $0.10 / $0.50 | Adaptive | `medium` | Jun 2026 |

* **Context:** On the current tokenizer (introduced with Claude Opus 4.7), 1M tokens is roughly 555k words or 2.5M Unicode characters. Earlier models fit about 750k words in 1M tokens, or about 150k words in 200k tokens.
* **Max output:** Synchronous Messages API limit. On the Message Batches API, Claude Opus 5.5, Claude Opus 5, Claude Sonnet 5.5, Claude Sonnet 5, Claude Haiku 5.5, Claude Opus 4.8, Claude Opus 4.7, Claude Opus 4.6, and Claude Sonnet 4.6 support up to 300k output tokens with the `output-300k-2026-03-24` beta header.
* **Price / MTok:** Base input / output price per million tokens. Batch API requests are 50% off. Prompt cache reads cost 10% of the base input price, with two exceptions: 2.5% on Claude Fable 5.2, Claude Mythos 5.2, Claude Fable 5.1, and Claude Mythos 5.1; and 5% on Claude Opus 5.6, Claude Opus 5.5, Claude Sonnet 5.6, and Claude Sonnet 5.5. See [Pricing](https://platform.claude.com/docs/en/about-claude/pricing) for the full list.
* **Thinking:** Adaptive thinking lets the model decide how much to think, steered by `effort`. Extended thinking is the manual `budget_tokens` mode on earlier models.
* **Default effort:** The `effort` parameter’s default on the Claude API. Models without a value don’t support the parameter.
* **Knowledge cutoff:** The reliable knowledge cutoff, meaning the date through which the model’s knowledge is most extensive and reliable.
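Because the cache-read rate differs by model, the base prices alone can understate the cost gap on cache-heavy workloads. The following is a minimal sketch that prices one request on each model, using the base prices and cache-read percentages above. The `request_cost` helper and the sample token counts are hypothetical. It ignores cache writes and batch discounts, and it omits Claude Haiku 5.5 because the table lists only a starting price for it.

```python
from decimal import Decimal

MTOK = Decimal(1_000_000)

# model -> (input $/MTok, output $/MTok, cache-read fraction of the input price)
RATES = {
    "Claude Fable 5.2": (Decimal("8"), Decimal("40"), Decimal("0.025")),
    "Claude Mythos 5": (Decimal("10"), Decimal("50"), Decimal("0.10")),
    "Claude Opus 5.6": (Decimal("4"), Decimal("20"), Decimal("0.05")),
    "Claude Sonnet 5.6": (Decimal("2"), Decimal("10"), Decimal("0.05")),
}


def request_cost(model: str, uncached_in: int, cached_in: int, out: int) -> Decimal:
    """Hypothetical helper: USD cost of one request, excluding cache writes."""
    input_rate, output_rate, read_fraction = RATES[model]
    total = (
        uncached_in * input_rate                    # full-price input tokens
        + cached_in * input_rate * read_fraction    # discounted cache reads
        + out * output_rate                         # output tokens
    )
    return total / MTOK


# Assumed workload: 20k fresh input, 500k cached input, 10k output tokens.
for name in RATES:
    print(f"{name}: ${request_cost(name, 20_000, 500_000, 10_000):.2f}")
# Claude Fable 5.2: $0.66
# Claude Mythos 5: $1.20
# Claude Opus 5.6: $0.38
# Claude Sonnet 5.6: $0.19
```

On this assumed workload, Claude Fable 5.2 costs 45% less than Claude Mythos 5 even though its base prices are only 20% lower, because most of the input is read from cache.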

## Specifications

### Model IDs

| Platform | Model ID |
| :---- | :---- |
| Claude API | `claude-mythos-5` |
| [Amazon Bedrock](https://platform.claude.com/docs/en/build-with-claude/claude-in-amazon-bedrock) | `anthropic.claude-mythos-5` |
| [Claude Models on Google Cloud (Google managed)](https://platform.claude.com/docs/en/build-with-claude/claude-models-on-google-cloud/google-managed) | `claude-mythos-5` |
| [Microsoft Foundry](https://platform.claude.com/docs/en/build-with-claude/claude-in-microsoft-foundry) | `claude-mythos-5` |
| [Claude Models on Google Cloud (Anthropic managed)](https://platform.claude.com/docs/en/build-with-claude/claude-models-on-google-cloud/anthropic-managed) | `claude-mythos-5` |
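Only Amazon Bedrock uses a different ID, so code that targets several platforms can keep the mapping in one place. The following is a minimal sketch of such a lookup. The IDs come from the table above; the platform keys and the `model_id` helper are hypothetical names, not part of any SDK.

```python
# Platform keys are hypothetical labels; the IDs are the published values.
MODEL_IDS = {
    "claude_api": "claude-mythos-5",
    "bedrock": "anthropic.claude-mythos-5",
    "google_cloud_google_managed": "claude-mythos-5",
    "microsoft_foundry": "claude-mythos-5",
    "google_cloud_anthropic_managed": "claude-mythos-5",
}


def model_id(platform: str) -> str:
    """Hypothetical helper: return the Claude Mythos 5 ID for a platform."""
    try:
        return MODEL_IDS[platform]
    except KeyError:
        # Fail on unknown platforms instead of guessing an ID.
        known = ", ".join(sorted(MODEL_IDS))
        raise ValueError(f"Unknown platform {platform!r}; expected one of: {known}") from None


print(model_id("claude_api"))  # claude-mythos-5
print(model_id("bedrock"))     # anthropic.claude-mythos-5
```

Each platform still has its own authentication and request setup, covered in the guides linked in the table.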

### Pricing

| Feature | Value |
| :---- | :---- |
| Input | $10 / MTok |
| Output | $50 / MTok |
| [5m cache write](https://platform.claude.com/docs/en/build-with-claude/prompt-caching) | $12.50 / MTok |
| [1h cache write](https://platform.claude.com/docs/en/build-with-claude/prompt-caching) | $20 / MTok |
| [Cache read](https://platform.claude.com/docs/en/build-with-claude/prompt-caching) | $1 / MTok |
| [Batch API](https://platform.claude.com/docs/en/build-with-claude/batch-processing) | 50% discount on input and output |

[Full price list](https://platform.claude.com/docs/en/about-claude/pricing)
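A cache write costs more than regular input, so caching pays off only once a prefix is reused. The following is a minimal sketch of that break-even point at the rates above, assuming the first request writes the prefix and every later request reads it before the cache expires. The function names are hypothetical.

```python
from decimal import Decimal

# Claude Mythos 5 rates in USD per MTok.
INPUT = Decimal("10")
CACHE_READ = Decimal("1")
CACHE_WRITE = {"5m": Decimal("12.50"), "1h": Decimal("20")}


def uncached_cost(requests: int) -> Decimal:
    """Cost per MTok of prefix when every request pays the base input price."""
    return requests * INPUT


def cached_cost(requests: int, ttl: str) -> Decimal:
    """Cost per MTok of prefix for one write plus (requests - 1) reads.

    Assumption: every request after the first is a cache hit.
    """
    return CACHE_WRITE[ttl] + (requests - 1) * CACHE_READ


def break_even_requests(ttl: str) -> int:
    """Smallest request count at which caching is strictly cheaper."""
    requests = 1
    while cached_cost(requests, ttl) >= uncached_cost(requests):
        requests += 1
    return requests


print(break_even_requests("5m"))  # 2
print(break_even_requests("1h"))  # 3
```

Each cache read saves $9 / MTok against the base input price. One read covers the $2.50 premium of a 5m write, and two reads are needed to cover the $10 premium of a 1h write.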

### Capabilities

| Feature | Value |
| :---- | :---- |
| [Context window](https://platform.claude.com/docs/en/build-with-claude/context-windows) | 1M tokens |
| Max output | 128K tokens |
| [Thinking](https://platform.claude.com/docs/en/build-with-claude/thinking) | Adaptive (always on) |
| [Default effort](https://platform.claude.com/docs/en/build-with-claude/effort) | `high` |
| Input → output | Text and images → text |
| Reliable knowledge cutoff | Jan 2026 |
| Training data cutoff | Jan 2026 |
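The context and output limits can be combined into a rough check of how much room a long prompt leaves for the response. The following is a minimal sketch using the approximate ratio of 555k words per 1M tokens on the current tokenizer. It assumes that 1M means 1,000,000 tokens, that 128K means 128,000 tokens, and that input and output share the context window. The helper names are hypothetical.

```python
import math

CONTEXT_WINDOW = 1_000_000   # assumption: 1M read as 1,000,000 tokens
MAX_OUTPUT = 128_000         # assumption: 128K read as 128,000 tokens
WORDS_PER_MTOK = 555_000     # approximate ratio for the current tokenizer


def estimate_tokens(words: int) -> int:
    """Hypothetical helper: rough token count for a word count, rounded up."""
    return math.ceil(words * 1_000_000 / WORDS_PER_MTOK)


def output_budget(prompt_words: int) -> int:
    """Hypothetical helper: output tokens left after the prompt.

    Assumption: input and output share the context window.
    """
    remaining = CONTEXT_WINDOW - estimate_tokens(prompt_words)
    # Cap at the output limit and never go below zero.
    return max(0, min(MAX_OUTPUT, remaining))


print(output_budget(400_000))  # 128000
print(output_budget(500_000))  # 99099
print(output_budget(600_000))  # 0
```

A word-based estimate suits early sizing only; actual token counts vary with the content.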

### Availability

| Feature | Value |
| :---- | :---- |
| [Status](https://platform.claude.com/docs/en/about-claude/model-deprecations) | Active (verification required) |
| Released | June 9, 2026 |
| Retirement | Not sooner than June 9, 2027 |
| Platforms | Claude API, [Amazon Bedrock](https://platform.claude.com/docs/en/build-with-claude/claude-in-amazon-bedrock), [Claude Models on Google Cloud (Google managed)](https://platform.claude.com/docs/en/build-with-claude/claude-models-on-google-cloud/google-managed), [Microsoft Foundry](https://platform.claude.com/docs/en/build-with-claude/claude-in-microsoft-foundry), [Claude Models on Google Cloud (Anthropic managed)](https://platform.claude.com/docs/en/build-with-claude/claude-models-on-google-cloud/anthropic-managed) |
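The retirement date is a lower bound, not a scheduled shutdown, so it works best as a planning deadline for migration. The following is a minimal sketch of a reminder check against that date. The helper names and the 90-day lead time are hypothetical choices, not Anthropic policy.

```python
from datetime import date

# Earliest possible retirement date; the model may remain available after it.
EARLIEST_RETIREMENT = date(2027, 6, 9)


def days_until_earliest_retirement(today: date) -> int:
    """Hypothetical helper: days left before retirement becomes possible."""
    return max(0, (EARLIEST_RETIREMENT - today).days)


def should_plan_migration(today: date, lead_days: int = 90) -> bool:
    """Hypothetical helper: True once inside the assumed lead time."""
    return days_until_earliest_retirement(today) <= lead_days


print(days_until_earliest_retirement(date(2026, 6, 9)))  # 365
print(should_plan_migration(date(2027, 4, 1)))           # True
```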

## Resources

<CardGroup cols={3}>
  <Card title="Migrate to Claude Mythos 5.2" icon="arrows-left-right" href="https://platform.claude.com/docs/en/models/fable-5-2/migration-guide#migrating-from-claude-mythos-5-to-claude-mythos-5-2">
    What changes when moving from Claude Mythos 5 to Claude Mythos 5.2.
  </Card>

  <Card title="Claude Mythos 5.2" icon="arrow-right" href="https://platform.claude.com/docs/en/models/mythos-5-2/overview">
    The current Mythos model: overview, specs, and resources.
  </Card>
</CardGroup>

## Reference

<CardGroup cols={3}>
  <Card title="System card" icon="file" href="https://www.anthropic.com/claude-fable-5-mythos-5-system-card">
    Safety evaluations and deployment decisions for Claude Fable 5 and Claude Mythos 5.
  </Card>

  <Card title="Pricing" icon="coins" href="https://platform.claude.com/docs/en/about-claude/pricing">
    Full price list, including batch discounts and prompt caching rates.
  </Card>

  <Card title="Model IDs and versioning" icon="fingerprint" href="https://platform.claude.com/docs/en/about-claude/models/model-ids-and-versions">
    How model IDs, aliases, and pinned snapshots work.
  </Card>

  <Card title="Model deprecations" icon="clock" href="https://platform.claude.com/docs/en/about-claude/model-deprecations">
    Lifecycle status and retirement commitments for every Claude model.
  </Card>
</CardGroup>